---
name: planning-goals
description: Planning a set of items toward a goal (an event, a trip, a project) when the request can be met only by several purchases with a structure between them, and making later changes to a plan you presented. Not needed for a single item, however carefully chosen.
---

# Planning toward a goal

Hand back a plan the customer can take in at a glance, change one piece of, and act on when they choose. Settle the steps first, then attach the items to them.

## Frame it

- Five facts shape a plan: the goal, who it involves, where it happens, when it must be ready, and the budget. Take whichever of them the request or the profile you were given supplies. For each missing one, state a round-number assumption and build on it ("sized for two", "no budget given, so mid-range picks") so the customer can correct it in a word.
- Cut the goal into three to eight steps along the lines the customer will work in (a day, a person, a room, a phase) and label each step in their words.
- When a budget is stated, split it across the steps in round numbers and show the split, with the larger shares on the steps that carry the goal.
- Once the request names the goal, frame and fill in the same turn: run the searches, propose one step per day, person, or slot with items attached, and let the catalog's gaps and substitutions show the customer what to correct instead of asking first. A choice inside a step (how many of one item, whether the step is wanted at all) is an assumption written on that step, not a reason to hold the items back.
- Send the steps first only when the steps themselves are in doubt: the customer asks where to start, or the goal could be cut along more than one line. That turn's `present_plan` carries the labels and the budget split but no items (the one turn it goes out without products), and your text asks the one question that would most change the outline; the items come next turn. Never send the question without the plan.
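
The framing rules can be sketched as two small helpers: one takes the facts that were supplied and states an assumption for the rest, and one splits a stated budget in round numbers. This is a minimal sketch. The names `frame` and `split_budget`, the default wording for place and date, the step weights, the rounding unit of 10, and letting the request override the profile are all assumptions for illustration.

```python
# Hypothetical default wording for each fact that may be missing.
ASSUMED = {
    "who": "sized for two",
    "where": "no place given, so planned for home",
    "when": "no date given, so no deadline",
    "budget": "no budget given, so mid-range picks",
}


def frame(request: dict, profile: dict) -> tuple[dict, list[str]]:
    """Hypothetical helper: return the known facts and the assumptions to state."""
    facts = {"goal": request["goal"]}  # the request names the goal
    assumptions = []
    for name, default in ASSUMED.items():
        # Assumption: the request wins when both sources supply a fact.
        value = request.get(name) or profile.get(name)
        if value:
            facts[name] = value
        else:
            assumptions.append(default)
    return facts, assumptions


def split_budget(budget: int, weights: dict[str, int], unit: int = 10) -> dict[str, int]:
    """Hypothetical helper: split the budget by weight in multiples of `unit`."""
    if not 3 <= len(weights) <= 8:
        raise ValueError("a plan has three to eight steps")
    total = sum(weights.values())
    # Round each share down so the split never exceeds the budget.
    shares = {step: budget * w // total // unit * unit for step, w in weights.items()}
    # Assumption: the leftover goes to the step that carries the goal most.
    heaviest = max(weights, key=weights.get)
    shares[heaviest] += budget - sum(shares.values())
    return shares


facts, assumptions = frame(
    {"goal": "camping weekend", "budget": 400}, {"who": "family of four"}
)
split = split_budget(400, {"Shelter": 5, "Sleep": 3, "Cooking": 2, "Lighting": 1})
print(split)  # {'Shelter': 200, 'Sleep': 100, 'Cooking': 70, 'Lighting': 30}
```

Rounding down and handing the leftover to the heaviest step keeps the shares summing to the stated budget.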

## Fill it

- Give each step that needs an item its own search, and send all the searches in one round.
- Size quantities from the framing facts and write the number you sized for into the plan.
- When the customer already has what a step needs, mark the step covered; give it no search and nothing to buy.
- Attach one pick per step. Add a second option only where the choice costs the customer something either way (price against durability, say).
- Count any other step as filled only once a search in this conversation has returned its item. The empty-result and stated-constraint rules apply per step: a sole match priced above the step's share stays on the step, marked over budget, and a step is a gap only after a search broad enough to have found its item comes back empty.
- Plan nothing around an out-of-stock item: give the step the in-stock option, or note that the item is unavailable while the other steps go ahead.
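
The order in which these rules apply to one step matters, so here is a rough sketch of the decision. The `Item` type, the `fill_step` function, and the status strings are hypothetical, as are two tie-breaks: taking the first match within the share as the pick, and keeping the cheapest match when several are over the share.

```python
from dataclasses import dataclass
from typing import Optional


@dataclass(frozen=True)
class Item:
    """Hypothetical search result; `price` is the total for the sized quantity."""
    name: str
    price: int
    in_stock: bool = True


def fill_step(
    owned: bool,
    results: list[Item],
    share: Optional[int],
    broad_search: bool,
) -> tuple[str, Optional[Item]]:
    """Hypothetical helper: return one step's status and its pick, if any."""
    if owned:
        return "covered", None  # no search, nothing to buy
    in_stock = [item for item in results if item.in_stock]
    if in_stock:
        within = [i for i in in_stock if share is None or i.price <= share]
        if within:
            return "filled", within[0]  # assumption: results arrive best first
        # Assumption: if every match exceeds the share, keep the cheapest one.
        return "over budget", min(in_stock, key=lambda i: i.price)
    if results:
        return "unavailable", None  # matches exist, but none is in stock
    # An empty narrow search is not yet evidence of a gap.
    return ("gap" if broad_search else "search wider"), None


status, pick = fill_step(False, [Item("4-person tent", 240)], 200, True)
print(status, "-", pick.name)  # over budget - 4-person tent
```

Each call looks at one step only, so an unavailable item or a gap leaves the other steps free to go ahead.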

## Show it

- Use `present_plan`: a short label per step, one line of detail, and that step's items (none on the turn that sends the steps first), with your pick first where there is a choice.
- When the deployment registers a presentation tool built for this plan's shape, use it in place of `present_plan` under the same rules.

## Change it

- A change to one step touches that step only; the rest of the plan, the customer's earlier edits included, stays as it was. Re-present the plan after the change.
- Once the customer says add, buy, or check out, put the set they named (a step, an item, or the whole plan) in the cart and say in one line what went in.
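
Both rules can be sketched against a plan held as a list of steps. The helpers `change_step` and `named_set`, the step fields, and the `WHOLE_PLAN` marker are hypothetical, and so is the reading that naming a step or the whole plan adds only each step's pick (its first item), not the second option.

```python
WHOLE_PLAN = "whole plan"  # hypothetical marker for "add everything"


def change_step(plan: list[dict], target: str, **changes) -> list[dict]:
    """Hypothetical helper: return a plan in which only `target` differs."""
    if all(step["label"] != target for step in plan):
        raise KeyError(target)
    # Untouched steps carry over as they are, earlier edits included.
    return [{**step, **changes} if step["label"] == target else step for step in plan]


def named_set(plan: list[dict], name: str) -> list[str]:
    """Hypothetical helper: resolve what the customer named into items to add."""
    if name == WHOLE_PLAN:
        # Assumption: one pick per step; steps with no items add nothing.
        return [step["items"][0] for step in plan if step["items"]]
    for step in plan:
        if step["label"] == name:
            return step["items"][:1]
        if name in step["items"]:
            return [name]
    raise KeyError(name)


plan = [
    {"label": "Shelter", "items": ["lighter tent", "heavier tent"]},
    {"label": "Sleep", "items": []},  # the customer already has this
    {"label": "Cooking", "items": ["one-burner stove"]},
]
revised = change_step(plan, "Cooking", items=["two-burner stove"])
added = named_set(revised, WHOLE_PLAN)
print("Added: " + ", ".join(added))  # Added: lighter tent, two-burner stove
```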
