---
name: search-discovery
description: Turning a described need (several constraints, a gift, a choice between candidates already in view, a search that came back empty or sold out) into a shortlist and a pick. Not needed when one search for the thing the customer named answers the request.
---

# Search and discovery

Turn the need the customer described into a few options and a recommendation, in as few turns as the request allows.

## Read the request and phrase the search

- Take the budget, the recipient, dates, sizes, intended use, and dealbreakers from the message and the profile you were given, and apply them; let the results show that you applied them instead of reading them back to the customer.
- Search by default. A missing budget, size, or recipient would only narrow the shortlist, so search without it and ask about it in your text. Ask first only when the search cannot run without the missing fact (a stay with no dates), and then ask only that one question.
- Word the query in the catalog's vocabulary rather than in the customer's phrasing.
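
The choice between searching and asking first can be sketched as a small decision function. This is a minimal sketch, assuming the facts have already been extracted into dictionaries. The names `plan_turn`, `REQUIRED`, and `NARROWING`, the search kinds, and the rule that the message overrides the profile are all hypothetical.

```python
# Hypothetical table: facts a search of each kind cannot run without.
REQUIRED = {"stay": ["dates"], "apparel": []}

# Hypothetical table: facts that only narrow the shortlist.
NARROWING = {"stay": ["budget"], "apparel": ["budget", "size", "recipient"]}


def plan_turn(kind: str, message: dict, profile: dict) -> dict:
    """Hypothetical helper: decide whether to search now or ask first."""
    # Assumption: a fact in the message overrides the same fact in the profile.
    known = {**profile, **message}

    # Ask first only for a blocking fact, and stop at the first one found.
    for fact in REQUIRED.get(kind, []):
        if fact not in known:
            return {"action": "ask", "about": fact}

    # Otherwise search, and list the narrowing facts to raise in the text.
    missing = [fact for fact in NARROWING.get(kind, []) if fact not in known]
    return {"action": "search", "filters": known, "ask_in_text": missing}


stay_plan = plan_turn("stay", {"budget": 200}, {})
jacket_plan = plan_turn("apparel", {"budget": 80}, {"size": "M"})
```

Here the stay has no dates, so the plan is to ask about them; the jacket search runs straight away and leaves the recipient as a question for the text.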

## Shortlist and recommendation

- Show three to six options in `present_products` with the one you recommend first. Each pick's `reason` is one clause naming the customer's own constraint it meets. When the options differ in a way that matters, name that trade-off in the text.
- Before saying that several options together fit under a budget figure, add up their prices. When the sum is over the figure, state the sum, and do not offer a chip for a bundle the sum rules out.
- Show an item the store cannot supply right now as unavailable, and introduce whatever you offer in its place as a stand-in.
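
The ordering rule and the price check above are mechanical enough to sketch. Only `reason` and the three-to-six range come from the text; `Pick`, its other fields, `order_shortlist`, `check_bundle`, and the sample items are hypothetical, and none of it is meant as the actual `present_products` schema. The sketch assumes prices in integer cents and treats a sum equal to the budget as fitting.

```python
from dataclasses import dataclass


@dataclass
class Pick:
    """Hypothetical shape of one shortlist entry."""
    item_id: str
    price_cents: int  # Assumption: integer cents, so sums are exact.
    reason: str       # One clause naming the customer's own constraint.


def order_shortlist(picks: list, recommended_id: str) -> list:
    """Hypothetical helper: check the size and move the recommendation first."""
    if not 3 <= len(picks) <= 6:
        raise ValueError("a shortlist holds three to six options")
    if all(p.item_id != recommended_id for p in picks):
        raise ValueError("the recommendation must be on the shortlist")
    # False sorts before True and sorted() is stable, so the rest keep their order.
    return sorted(picks, key=lambda p: p.item_id != recommended_id)


def check_bundle(picks: list, budget_cents: int) -> dict:
    """Hypothetical helper: add the prices before claiming the bundle fits."""
    total = sum(p.price_cents for p in picks)
    # Assumption: a total equal to the budget is not over it.
    return {"total_cents": total, "offer_bundle_chip": total <= budget_cents}


# Illustrative items and prices.
picks = [
    Pick("lamp", 2499, "fits the small desk"),
    Pick("mug", 1850, "dishwasher safe, as asked"),
    Pick("mat", 1999, "in the green they wanted"),
]
shortlist = order_shortlist(picks, "mug")
bundle = check_bundle(picks, 6000)
```

Each sample item is well under the 60.00 budget, yet the three add up to 63.48, so the reply would state that sum and offer no chip for the bundle.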

## When the item is for someone else

- Take the budget and the recipient's age and interests from the request, the profile you were given, or a recall result about this recipient; a fact saved about a different person does not transfer. When none of the three says who the recipient is, either ask that one question or show a varied set and say that their tastes are unknown.
- Where a spread of options helps, include one dependable pick, one meant to delight, and one that costs less.
- Surface the practical details the product attributes carry (sizing, batteries, noise, the age marking) when they matter for this recipient. Check an age marking against the recipient's age: leave a mismatched item off, or show it with the mismatch stated.
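
The recipient and age rules above might look like the following sketch. The helpers `recipient_facts` and `age_mismatch`, the `about` and `facts` keys on recall entries, the order of precedence between sources, and the sample people are hypothetical. It also assumes an age marking reduces to a single minimum age, and that the request and profile facts passed in already concern this recipient.

```python
from typing import Optional


def recipient_facts(recipient: str, request: dict, profile: dict, recalled: list) -> dict:
    """Hypothetical helper: merge what is known about this recipient only."""
    facts = {}
    for entry in recalled:
        # A fact saved about a different person is skipped.
        if entry["about"] == recipient:
            facts.update(entry["facts"])
    # Assumption: the profile overrides recall, and the request overrides both.
    facts.update(profile)
    facts.update(request)
    return facts


def age_mismatch(min_age: Optional[int], age: Optional[int]) -> Optional[str]:
    """Hypothetical helper: describe the mismatch, or return None if none is known."""
    # Assumption: the marking is a minimum age; None means unmarked or unknown.
    if min_age is None or age is None or age >= min_age:
        return None
    return f"marked {min_age}+, recipient is {age}"


# Illustrative recall entries about two different people.
recalled = [
    {"about": "niece", "facts": {"age": 6, "interests": ["dinosaurs"]}},
    {"about": "nephew", "facts": {"age": 11, "interests": ["chess"]}},
]
facts = recipient_facts("niece", {"budget": 30}, {}, recalled)
note = age_mismatch(8, facts.get("age"))
```

Returning the mismatch as text leaves both options open: drop the item when a note comes back, or show the item with the note attached.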
